# Guided Demo — Stage-by-Stage Walkthrough

You're going to run the **same agent four times**, flipping one more switch on between runs, and watch it get progressively better at the same job.

**The task:** prepare a company briefing. You ask the agent to brief you on a (fictional) company before a meeting. At Stage 0 it guesses. By Stage 3 it's searching data sources, delegating fact-checking to a sub-agent, and remembering your preferences from last time.

**The only file you edit:** [`config.py`](./config.py). Three boolean switches.

```bash
./workshop demo     # from the repo root, every time
```

---

## Stage 0 — Basic Chat

**Config:** everything `False` · **Primitive:** `ClaudeSDKClient` + `system_prompt`

### What to do

1. Make sure all three toggles in `config.py` are `False` (they are by default).
2. Run `./workshop demo` (or `python 01-guided-demo/agent.py`).
3. At the prompt, press Enter to use the default request (a briefing on Tinplate Merchant Systems).

### What to observe

The agent will **try** to produce a briefing. It'll be articulate, well-structured, and… probably wrong. Or vague. Or hedged with phrases like "as of my training data" and "I don't have current information about…"

This is the baseline. You're talking to a very capable model with a good system prompt and **zero ability to look anything up**. It knows *how* to write a briefing; it just has nothing recent to put in it.

**Try asking a follow-up** like "what was their Q4 revenue specifically?" — the agent has no way to answer with confidence.

### What's happening under the hood

Open [`agent.py`](./agent.py) and find the `build_options()` function. With all toggles `False`, it returns:

```python
ClaudeAgentOptions(
    model="claude-sonnet-4-6",
    system_prompt=BASE_SYSTEM_PROMPT,
    mcp_servers={},         # ← empty
    allowed_tools=[],       # ← empty
    agents=None,            # ← none
    hooks=None,             # ← none
    permission_mode="bypassPermissions",
)
```

That's it. A model, a system prompt, and nothing else. The SDK still handles the connection lifecycle, streaming, and message parsing — but there's no agentic loop yet because there are no tools to call. The model responds once and it's done.
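Here's a minimal sketch of what that single turn looks like from the caller's side: send one request, then read messages until the stream ends. It's not the code in `agent.py`. The `ask()` helper and `StubClient` are hypothetical, and the stub only mimics the `query()` / `receive_response()` pair on `ClaudeSDKClient` so you can run this offline.

```python
import asyncio
from types import SimpleNamespace


async def ask(client, request: str) -> str:
    """Hypothetical helper: send one request and join the text blocks that stream back."""
    await client.query(request)
    parts = []
    async for message in client.receive_response():
        content = getattr(message, "content", None)
        if not isinstance(content, list):
            continue  # skip messages that carry no list of content blocks
        parts.extend(block.text for block in content if hasattr(block, "text"))
    return "".join(parts)


class StubClient:
    """Hypothetical offline stand-in for ClaudeSDKClient: one canned reply, then done."""

    async def query(self, prompt: str) -> None:
        self.prompt = prompt

    async def receive_response(self):
        yield SimpleNamespace(content=[SimpleNamespace(text="I don't have current information.")])
        yield SimpleNamespace(subtype="success")  # stand-in for the closing result message


reply = asyncio.run(ask(StubClient(), "Brief me on Tinplate Merchant Systems"))
print(reply)  # I don't have current information.
```

With the real SDK you'd likely open the client with `async with ClaudeSDKClient(options=options) as client:` and pass it to `ask()` in place of the stub.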

---

## Stage 1 — Tools

**Config:** `ENABLE_TOOLS = True` · **Primitive:** `@tool` + `create_sdk_mcp_server`

### What to do

1. Open `config.py` and flip the first switch:
   ```python
   ENABLE_TOOLS = True   # ← changed
   ```
2. Re-run `./workshop demo`. Same request as before.

### What to observe

This time you'll see yellow `→ calling ...` lines in the output — that's the agent using its new tools:

```
→ calling mcp__research__search_company_news(company='Tinplate Merchant Systems', topic='product')
  ← tool returned: Recent news for Tinplate Merchant Systems: [2026-02-18] Tinplate Merchant Systems launches...
→ calling mcp__research__get_company_financials(company='Tinplate Merchant Systems')
  ← tool returned: {"company": "Tinplate Merchant Systems", "industry": "Financial Technology"...
```

And the briefing that follows is **actually grounded.** Specific dates, specific dollar figures, recent product launches, all cited. Same question, night-and-day answer.

**Try asking follow-ups** that require cross-referencing — "who did they hire recently and where did that person come from?" The agent will go back to its tools.

### What just happened

Two things got wired into `ClaudeAgentOptions`:

```python
mcp_servers={"research": research_server},   # ← bundle of tools
allowed_tools=[
    "mcp__research__search_company_news",
    "mcp__research__get_company_financials",
    "mcp__research__get_recent_press_releases",
    "mcp__research__get_competitive_landscape",
],
```

Now the SDK runs a **real agentic loop.** Instead of a single response, a request plays out like this:
1. The model sees the tools in its context
2. The model decides which to call and with what arguments
3. The SDK executes those calls locally (in this process, no subprocess)
4. The SDK sends the results back to the model
5. Steps 2 through 4 repeat until the model has what it needs, and then it writes the briefing

You didn't write the loop. You wrote the tools — the SDK handles orchestration.
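If you're curious what that orchestration amounts to, here's a toy version. It's a sketch of the general pattern, not the SDK's internals: `run_loop`, `scripted_model`, the message dicts, and the `max_turns` cap are all made up for illustration, and the tool is a stub.

```python
import asyncio


async def get_company_financials(args: dict) -> dict:
    # Stub tool: returns placeholder text in the tool-result shape used by tools.py.
    return {"content": [{"type": "text", "text": f"financials for {args['company']}"}]}


def scripted_model(messages: list, tools: dict) -> dict:
    """Hypothetical stand-in for the model: call one tool if it can, then answer."""
    results = [m["text"] for m in messages if m["role"] == "tool"]
    if tools and not results:
        return {"tool": "get_company_financials",
                "args": {"company": "Tinplate Merchant Systems"}}
    return {"answer": f"Briefing based on {len(results)} tool result(s)"}


async def run_loop(model, tools: dict, request: str, max_turns: int = 10) -> str:
    """Hypothetical agentic loop: ask the model, run its tool call, feed back, repeat."""
    messages = [{"role": "user", "text": request}]
    for _ in range(max_turns):  # assumed safety cap so a looping model can't run forever
        step = model(messages, tools)
        if "answer" in step:
            return step["answer"]
        result = await tools[step["tool"]](step["args"])  # runs in this process
        messages.append({"role": "tool", "text": result["content"][0]["text"]})
    raise RuntimeError("no answer within max_turns")


tools = {"get_company_financials": get_company_financials}
stage0 = asyncio.run(run_loop(scripted_model, {}, "Brief me on Tinplate"))
stage1 = asyncio.run(run_loop(scripted_model, tools, "Brief me on Tinplate"))
print(stage0)  # Briefing based on 0 tool result(s)
print(stage1)  # Briefing based on 1 tool result(s)
```

Notice that Stage 0 is the same loop with an empty toolbox: it exits on the first pass.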

### Look at the code

Open [`tools.py`](./tools.py). Each tool is a `@tool`-decorated async function:

```python
from claude_agent_sdk import tool


@tool(
    "search_company_news",                    # name the model sees
    "Search recent news coverage about...",   # tells the model when to use it
    {"company": str, "topic": str},           # input schema (auto-converted to JSON Schema)
)
async def search_company_news(args: dict) -> dict:
    # your logic here — read a DB, call an API, whatever
    return {"content": [{"type": "text", "text": "..."}]}
```

At the bottom of `tools.py`, `create_sdk_mcp_server()` bundles the tools into one server object. That object is what goes into `mcp_servers`.
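Two small translations happen along the way: the `{"company": str}` shorthand becomes JSON Schema, and each tool gets a qualified name of the form `mcp__<server key>__<tool name>`, which is what `allowed_tools` lists. A rough sketch of both, with hypothetical helpers (`to_json_schema`, `qualified_name`). The type mapping and "every field is required" are assumptions, so the SDK's actual conversion may differ in detail.

```python
# Assumed mapping from Python types to JSON Schema type names.
JSON_TYPES = {str: "string", int: "integer", float: "number", bool: "boolean"}


def to_json_schema(shorthand: dict) -> dict:
    """Hypothetical helper: expand {"field": type} into a JSON Schema object."""
    return {
        "type": "object",
        "properties": {name: {"type": JSON_TYPES[t]} for name, t in shorthand.items()},
        "required": list(shorthand),  # assumption: every listed field is required
    }


def qualified_name(server_key: str, tool_name: str) -> str:
    """Hypothetical helper: build the name that goes in allowed_tools."""
    return f"mcp__{server_key}__{tool_name}"


schema = to_json_schema({"company": str, "topic": str})
name = qualified_name("research", "search_company_news")
print(schema["required"])  # ['company', 'topic']
print(name)                # mcp__research__search_company_news
```

If you rename the `"research"` key in `mcp_servers`, expect to update every matching entry in `allowed_tools` too.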

---

## Stage 2 — Sub-agents

**Config:** `ENABLE_SUBAGENTS = True` · **Primitive:** `AgentDefinition` + the `Task` tool

### What to do

1. Open `config.py` and flip the second switch (keep the first one on):
   ```python
   ENABLE_TOOLS = True
   ENABLE_SUBAGENTS = True   # ← changed
   ```
2. Re-run `./workshop demo`.

### What to observe

Watch the console for `Task` tool calls. Something like:

```
→ calling Task(subagent_type='researcher', prompt='Find Tinplate Merchant Systems recent product announcements and Q4 financials')
  ← tool returned: [researcher's full findings condensed into one message]
→ calling Task(subagent_type='fact_checker', prompt='Verify: Q4 2025 revenue was $118M, embedded lending launched Feb 2026')
  ← tool returned: CONFIRMED: Q4 revenue $118M (press release Feb 10). CONFIRMED: Tinplate Capital launched Feb 18.
```

The main agent isn't searching anymore — it's **coordinating.** A researcher sub-agent does the digging, a fact-checker verifies key claims before they land in your briefing.

The briefing quality might not feel dramatically different from Stage 1 for a simple request. The gain shows up on **complex requests** — try "compare Tinplate and Bucklefern Commerce Holdings on product velocity and financial health." The main agent can spawn parallel researchers for each company and synthesize their findings without drowning in raw search results.
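The shape of that comparison is a fan-out followed by a merge. A minimal sketch using plain `asyncio.gather` as a stand-in for parallel `Task` calls; `research`, `compare`, and the delay are hypothetical, and in the demo it's the model, not your code, that decides whether to split the work this way.

```python
import asyncio


async def research(company: str) -> str:
    """Hypothetical stand-in for one researcher sub-agent run."""
    await asyncio.sleep(0.05)  # placeholder for the sub-agent's own tool calls
    return f"{company}: condensed findings"  # one short message, no raw search results


async def compare(companies: list) -> str:
    """Hypothetical orchestrator step: one researcher per company, then merge."""
    # gather runs the coroutines concurrently and returns results in input order
    findings = await asyncio.gather(*(research(c) for c in companies))
    return "\n".join(findings)


report = asyncio.run(compare(["Tinplate Merchant Systems", "Bucklefern Commerce Holdings"]))
print(report)
```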

### What just happened

One more SDK option got populated:

```python
agents={
    "researcher": AgentDefinition(
        description="Gathers raw information about a company...",
        prompt="You are a thorough research analyst...",
        tools=[...research tools...],
        model="haiku",
    ),
    "fact_checker": AgentDefinition(...),
},
allowed_tools=["Task", ...research tools...],
```

Now the main agent has a `Task` tool. When it calls `Task(subagent_type="researcher", prompt="...")`, the SDK:
1. Spins up a **completely isolated conversation** with the researcher's system prompt
2. Gives the researcher its own tool allowlist and its own model (`haiku`, which is cheap and fast)
3. Runs the researcher to completion: *its* tool calls, *its* back-and-forth, all in *its* context
4. Returns only the final answer to the main agent

**This is context engineering.** The main agent's context window stays clean. It sees "here's what the researcher found," not the twelve tool calls and three dead ends the researcher took to get there.
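To make the isolation concrete, here's a toy model of a `Task` call, not the SDK's implementation. `SubAgent`, `run_task`, and the stub tools are hypothetical, and the "researcher" is scripted to call each allowed tool once. The point is which list each message ends up in.

```python
from dataclasses import dataclass


@dataclass
class SubAgent:
    """Hypothetical, trimmed-down analogue of AgentDefinition."""
    prompt: str
    tools: list


def run_task(agent: SubAgent, prompt: str, all_tools: dict) -> str:
    """Hypothetical Task call: fresh context in, one message out."""
    # The sub-agent starts from its own system prompt plus the Task prompt, nothing else.
    context = [("system", agent.prompt), ("user", prompt)]
    for name in agent.tools:  # tools outside the allowlist are never called
        context.append(("tool", all_tools[name](prompt)))
    findings = [text for role, text in context if role == "tool"]
    # `context` is dropped on return; only this summary reaches the caller.
    return f"Summary of {len(findings)} findings"


all_tools = {  # stub tools returning placeholder text
    "search_company_news": lambda query: "raw news results",
    "get_company_financials": lambda query: "raw financials",
    "save_memory": lambda query: "saved",
}
researcher = SubAgent(
    prompt="You are a thorough research analyst...",
    tools=["search_company_news", "get_company_financials"],
)

main_context = [("user", "Brief me on Tinplate Merchant Systems")]
main_context.append(("tool", run_task(researcher, "Find Q4 financials", all_tools)))
print(main_context[-1])  # ('tool', 'Summary of 2 findings')
```

However many tool calls the researcher makes, `main_context` grows by exactly one entry.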

### Agents vs. sub-agents — the mental model

| | Main agent | Sub-agent |
|---|---|---|
| **Who defines it** | You, via `ClaudeAgentOptions` | You, via `AgentDefinition` |
| **Who invokes it** | You, via `client.query()` | The main agent, via `Task(...)` |
| **Context window** | The one you're watching | Its own, isolated |
| **Sees conversation history?** | Yes, all of it | No, only the prompt the main agent passes to `Task` |
| **Return value** | Streams to you | Single message back to main agent |

The main agent is the one you're *talking to.* Sub-agents are *its* workers.

### Look at the code

Open [`subagents.py`](./subagents.py). The definitions are about 15 lines each — `description` (when should the orchestrator use this?), `prompt` (the sub-agent's system prompt), `tools` (its allowlist), `model` (optional override).

---

## Stage 3 — Memory & Context

**Config:** `ENABLE_MEMORY = True` · **Primitive:** `hooks` + a persistence tool

### What to do

1. Open `config.py` and flip the third switch:
   ```python
   ENABLE_TOOLS = True
   ENABLE_SUBAGENTS = True
   ENABLE_MEMORY = True   # ← changed
   ```
2. Run `./workshop demo`.
3. During the run, **express a preference.** Something like "I prefer bullet points over paragraphs" or "keep briefings under 200 words." Watch for a `save_memory` tool call.
4. **Exit and run again.** The demo should list what the agent remembered about you before you type anything, and the next briefing should follow it.

### What to observe

**First run:** After the briefing, look for a line like:
```
→ calling mcp__memory__save_memory(category='preferences', note='User prefers bullet points over prose paragraphs')
```

**Second run:** Before the agent even starts, you'll see:
```
Loaded memories from previous sessions:
  • [preferences] User prefers bullet points over prose paragraphs  (2026-03-05 14:32)
```

And the briefing it produces should honor that preference — without you having to repeat yourself.

**This persists through terminal restarts.** Open `memory_store.json` to see the raw store. Delete that file (or run `./workshop reset`) to clear it.

### What just happened

Two complementary pieces:

**A tool to WRITE memories:**

```python
mcp_servers["memory"] = make_memory_server()
allowed_tools.extend(["mcp__memory__save_memory", "mcp__memory__list_memories"])
```

The agent can now call `save_memory(category, note)` to persist something. Standard tool — same `@tool` decorator pattern from Stage 1.
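The body of a tool like that can be very small. A minimal sketch that keeps its own JSON list of `category` / `note` records. `load_memories` is a hypothetical helper, the `@tool` decorator is left off so this runs without the SDK, and it writes to a temp directory so your real store stays untouched.

```python
import asyncio
import json
import tempfile
from pathlib import Path

# Temp location for this sketch only; the demo keeps its own memory_store.json.
STORE = Path(tempfile.mkdtemp()) / "memory_store.json"


def load_memories() -> list:
    """Hypothetical helper: a missing file means nothing is remembered yet."""
    return json.loads(STORE.read_text()) if STORE.exists() else []


async def save_memory(args: dict) -> dict:
    """Append one record and rewrite the file."""
    memories = load_memories()
    memories.append({
        "category": args["category"],
        "note": args["note"],
    })
    STORE.write_text(json.dumps(memories, indent=2))
    return {"content": [{"type": "text", "text": f"Saved to {args['category']}."}]}


result = asyncio.run(save_memory({
    "category": "preferences",
    "note": "User prefers bullet points over prose paragraphs",
}))
print(result["content"][0]["text"])  # Saved to preferences.
```

Because the state lives in a file rather than in the process, it survives a restart, and deleting the file is all a reset takes.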

**A hook to READ memories:**

```python
hooks = {"UserPromptSubmit": [memory_hook]}   # ← each entry is a HookMatcher wrapping the callback
```

**Hooks are different from tools.** A tool is something the model *chooses* to call. A hook is a Python callback that **fires automatically on SDK lifecycle events.** The model never sees the hook itself, only its effects (such as injected context).

The `UserPromptSubmit` hook fires every time a user message is about to be sent to the model. Our hook reads `memory_store.json` and returns:

```python
return {
    "hookSpecificOutput": {
        "hookEventName": "UserPromptSubmit",
        "additionalContext": "MEMORIES FROM PREVIOUS SESSIONS:\n- [preferences] User prefers bullet points...",
    }
}
```

The SDK weaves `additionalContext` into the system context before the message goes out. So the model sees your preferences as if you'd told it this session — but you didn't have to.
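Put together, the read side might look like this. It's a sketch, not the code in `memory.py`: `inject_memories` is a hypothetical name, and it reads from a temp file. The three parameters follow the Python SDK's hook callback shape (event input, tool-use ID, context).

```python
import asyncio
import json
import tempfile
from pathlib import Path

# Temp location for this sketch only.
STORE = Path(tempfile.mkdtemp()) / "memory_store.json"


async def inject_memories(input_data: dict, tool_use_id, context) -> dict:
    """Hypothetical UserPromptSubmit callback: turn stored notes into extra context."""
    memories = json.loads(STORE.read_text()) if STORE.exists() else []
    if not memories:
        return {}  # nothing stored yet, so add nothing
    # This sketch's record layout: {"category": ..., "note": ...}
    lines = [f"- [{m['category']}] {m['note']}" for m in memories]
    return {
        "hookSpecificOutput": {
            "hookEventName": "UserPromptSubmit",
            "additionalContext": "MEMORIES FROM PREVIOUS SESSIONS:\n" + "\n".join(lines),
        }
    }


# Call the hook by hand, first with an empty store and then with one saved note.
first_run = asyncio.run(inject_memories({}, None, None))
STORE.write_text(json.dumps([{"category": "preferences", "note": "Prefers bullet points"}]))
second_run = asyncio.run(inject_memories({}, None, None))
print(first_run)  # {}
print(second_run["hookSpecificOutput"]["additionalContext"])
```

To register it you'd wrap it as `HookMatcher(hooks=[inject_memories])` and put that in the `"UserPromptSubmit"` list.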

### Tools vs. hooks — the distinction

| | Tool | Hook |
|---|---|---|
| **Who triggers it** | The model, mid-turn | The SDK, on lifecycle events |
| **Model aware of it?** | Yes — it's in the tool list | No — invisible to the model |
| **When it fires** | Whenever the model decides | Fixed events: `UserPromptSubmit`, `PreToolUse`, `PostToolUse`, `Stop`, etc. |
| **Use it for** | Capabilities the agent needs | Guardrails, context injection, audit logging, blocking dangerous ops |

Memory needs both: a **tool** so the agent can *choose* what to remember, and a **hook** so the remembered context gets *automatically* injected.
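The guardrail use from the table is where the two meet: a `PreToolUse` hook can veto a tool call the model already chose to make. This isn't part of the demo. It's a sketch with a hypothetical `guard_memory` callback and an arbitrary keyword list, assuming the SDK's `tool_name` / `tool_input` input fields and `permissionDecision` output field; check the hooks reference for your SDK version.

```python
import asyncio

BLOCKED_WORDS = ("password", "api key")  # hypothetical and deliberately naive


async def guard_memory(input_data: dict, tool_use_id, context) -> dict:
    """Hypothetical PreToolUse callback: refuse to persist notes that look like secrets."""
    if input_data.get("tool_name") != "mcp__memory__save_memory":
        return {}  # some other tool: no opinion
    note = input_data.get("tool_input", {}).get("note", "").lower()
    if any(word in note for word in BLOCKED_WORDS):
        return {
            "hookSpecificOutput": {
                "hookEventName": "PreToolUse",
                "permissionDecision": "deny",  # assumed field names, per the lead-in
                "permissionDecisionReason": "Refusing to store a possible secret.",
            }
        }
    return {}


def check(note: str) -> dict:
    """Call the hook by hand with a fake save_memory event."""
    event = {"tool_name": "mcp__memory__save_memory", "tool_input": {"note": note}}
    return asyncio.run(guard_memory(event, None, None))


print(check("Prefers bullet points"))  # {}
print(check("My password is ...")["hookSpecificOutput"]["permissionDecision"])  # deny
```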

### Look at the code

Open [`memory.py`](./memory.py). The tool half looks familiar — `@tool` decorator, MCP server. The hook half is the new shape: an async function with a specific signature, wrapped in `HookMatcher`.

---

## That's the progressive demo

You just saw one task get progressively better by layering on SDK primitives — each one adding a distinct capability, none of them requiring you to write an agentic loop.

**The lesson is in `agent.py:build_options()`.** Open it. Read it top to bottom. Every toggle in `config.py` maps to one block in that function, and each block sets exactly one SDK option. That's the whole API surface you need for production agents.
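As a reading aid, here's the toggle-to-option mapping from the stages above collapsed into one function. It's a sketch, not a copy of `agent.py`: `sketch_options` and the two list names are hypothetical, it returns a plain dict instead of `ClaudeAgentOptions`, and strings stand in for the real server, agent, and hook objects.

```python
# Hypothetical constant names; the tool names come from the stages above.
RESEARCH_TOOLS = [
    "mcp__research__search_company_news",
    "mcp__research__get_company_financials",
    "mcp__research__get_recent_press_releases",
    "mcp__research__get_competitive_landscape",
]
MEMORY_TOOLS = ["mcp__memory__save_memory", "mcp__memory__list_memories"]


def sketch_options(tools: bool, subagents: bool, memory: bool) -> dict:
    """Hypothetical outline of build_options(): one block per toggle."""
    mcp_servers, allowed_tools = {}, []
    agents = hooks = None
    if tools:  # Stage 1
        mcp_servers["research"] = "<research server>"
        allowed_tools.extend(RESEARCH_TOOLS)
    if subagents:  # Stage 2
        agents = {"researcher": "<AgentDefinition>", "fact_checker": "<AgentDefinition>"}
        allowed_tools.insert(0, "Task")
    if memory:  # Stage 3
        mcp_servers["memory"] = "<memory server>"
        allowed_tools.extend(MEMORY_TOOLS)
        hooks = {"UserPromptSubmit": ["<HookMatcher>"]}
    return {"mcp_servers": mcp_servers, "allowed_tools": allowed_tools,
            "agents": agents, "hooks": hooks}


# Stage n turns on the first n switches.
counts = [len(sketch_options(n >= 1, n >= 2, n >= 3)["allowed_tools"]) for n in range(4)]
print(counts)  # [0, 4, 5, 7]
```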

**Want to see exactly what the model sees?** Run `./workshop demo --show-prompt`. It dumps the full assembled system context — prompt, allowed tools, sub-agent definitions, hooks — everything the SDK built from your config. Run it at each stage and watch the context grow.

During the break, try:
- Asking for a comparison briefing (Tinplate vs. Bucklefern)
- Telling the agent an unusual preference and seeing if it sticks
- Swapping `MODEL` to `"claude-opus-4-6"` and re-running
- `./workshop reset` then re-running to watch the agent forget

Then head to [`../02-breakouts/`](../02-breakouts/).
