# 01 — Guided Demo

**One agent. One task. Four runs.** Flip one switch between runs and watch the agent get progressively better at preparing a company briefing.

---

## The loop

1. Run `./workshop demo` (from the repo root)
2. Read the output
3. Open `config.py` and flip the next switch
4. Repeat until you've run all four stages

**`config.py` is the only file you edit.** It holds three boolean switches, and you flip them one at a time.
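
As a rough picture of the edit you make each time, here is a minimal sketch of the switches right after the first flip. The three names come from this README; writing them as plain module-level constants is an assumption, and the real file also holds stretch goals that are left out here.

```python
# Sketch of the switches in config.py, set up for the Stage 1 run.
# Assumption: each switch is a plain module-level boolean.
ENABLE_TOOLS = True       # Stage 1: just flipped from False to True
ENABLE_SUBAGENTS = False  # Stage 2: flip this one next
ENABLE_MEMORY = False     # Stage 3: flip this one last
```

Changing a single line per run means any difference in the briefing is easier to attribute to the capability you just turned on.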

---

## The stages

→ **See [`GUIDE.md`](./GUIDE.md) for the full stage-by-stage walkthrough:** what to do, what to observe, and what's happening under the hood at each stage.

| Stage | Switch | What changes |
|---|---|---|
| 0 | *(all off)* | Baseline: plain chat with a system prompt |
| 1 | `ENABLE_TOOLS` | Agent can look things up with research tools |
| 2 | `ENABLE_SUBAGENTS` | Agent delegates to specialist sub-agents |
| 3 | `ENABLE_MEMORY` | Agent remembers between runs |
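
The table lists only the switch that changes at each stage. The sketch below spells out the full switch state per stage, assuming the stages are cumulative (earlier switches stay on). `switches_for_stage` and `STAGE_SWITCHES` are hypothetical names for illustration, not part of the repo.

```python
# Switch names in stage order, taken from the table.
STAGE_SWITCHES = ("ENABLE_TOOLS", "ENABLE_SUBAGENTS", "ENABLE_MEMORY")


def switches_for_stage(stage: int) -> dict:
    """Hypothetical helper: map each switch name to its value at `stage`.

    Assumption: stages are cumulative, so stage N has the first N switches on.
    """
    if not 0 <= stage <= len(STAGE_SWITCHES):
        raise ValueError(f"stage must be between 0 and {len(STAGE_SWITCHES)}")
    return {name: index < stage for index, name in enumerate(STAGE_SWITCHES)}


# Print the switch state for each of the four runs (stages 0 through 3).
for stage in range(len(STAGE_SWITCHES) + 1):
    print(stage, switches_for_stage(stage))
```

Under that assumption, Stage 2 runs with `ENABLE_TOOLS` and `ENABLE_SUBAGENTS` on and `ENABLE_MEMORY` off.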

---

## Available companies (mock data)

- **Tinplate Merchant Systems** — mid-market fintech, high growth, not yet profitable
- **Bucklefern Commerce Holdings** — mature public company, growth slowing
- **Ironvane Freight Systems** — supply chain software, recent leadership change

The data is interlinked: Ironvane's departing CPO shows up in Tinplate's hiring news, which gives the fact-checker sub-agent a concrete cross-reference to verify.
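
To make that kind of check concrete, here is a minimal sketch that matches departures at one company against hires at another. It uses a simple set intersection as a stand-in for the sub-agent's reasoning. The record fields (`person`, `event`), the placeholder names, and `corroborated_moves` are all hypothetical; they do not reflect the actual schema or contents of `mock_data/*.json`.

```python
# Hypothetical records: field names and people are placeholders,
# not the real contents of mock_data/*.json.
ironvane_news = [
    {"person": "PERSON_A", "role": "CPO", "event": "departure"},
]
tinplate_news = [
    {"person": "PERSON_A", "event": "hire"},
    {"person": "PERSON_B", "event": "hire"},
]


def corroborated_moves(origin_news: list, destination_news: list) -> list:
    """Hypothetical helper: people who left one company and joined the other."""
    departed = {item["person"] for item in origin_news if item["event"] == "departure"}
    hired = {item["person"] for item in destination_news if item["event"] == "hire"}
    # A move counts as corroborated only when both sources mention the person.
    return sorted(departed & hired)


print(corroborated_moves(ironvane_news, tinplate_news))  # ['PERSON_A']
```

A claim that appears in only one company's records (`PERSON_B` here) stays uncorroborated.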

---

## File map

| File | Purpose | Edit it? |
|---|---|---|
| **`config.py`** | The three switches + stretch goals | **YES** |
| `GUIDE.md` | Stage-by-stage walkthrough | No (read it!) |
| `agent.py` | Entry point. **`build_options()` is the lesson**, so read it. | No |
| `tools.py` | `@tool`-decorated research tools | Peek at Stage 1 |
| `subagents.py` | `AgentDefinition` specs | Peek at Stage 2 |
| `memory.py` | Memory tool + context-injection hook | Peek at Stage 3 |
| `mock_data/*.json` | Fictional company data | No |
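
Before you open `agent.py`, it may help to see one way the switches and these files could fit together. This is a minimal sketch, not the real `build_options()`: each switch adds one group of capabilities, and it uses a plain `dict` of strings in place of real tool, agent, and hook objects. The function name, dict keys, prompt text, and the hook entry are placeholders; the tool and sub-agent names come from `GUIDE.md`.

```python
def build_options_sketch(
    enable_tools: bool, enable_subagents: bool, enable_memory: bool
) -> dict:
    """Stand-in for build_options(); the dict keys are placeholders."""
    # Stage 0: a system prompt and nothing else.
    options = {
        "system_prompt": "You prepare company briefings.",  # placeholder text
        "tools": [],
        "agents": [],
        "hooks": [],
    }
    if enable_tools:
        # Stage 1: research tools (the role of tools.py).
        options["tools"].append("search_company_news")
    if enable_subagents:
        # Stage 2: specialist sub-agents (the role of subagents.py).
        options["agents"].append("fact_checker")
    if enable_memory:
        # Stage 3: a memory tool plus a context-injection hook (the role of memory.py).
        options["tools"].append("save_memory")
        options["hooks"].append("<context-injection hook>")  # placeholder
    return options


# The Stage 1 run: tools on, everything else off.
print(build_options_sketch(True, False, False)["tools"])  # ['search_company_news']
```

In this shape the task and the prompt stay fixed across runs, and only the options passed to the agent grow.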

---

→ When you've done all four stages, head to [`../02-breakouts/`](../02-breakouts/).
